---
title: Claude Opus 4.5
url: https://platform.claude.com/docs/en/models/opus-4-5/overview
description: "Claude Opus 4.5 reference: lifecycle status, model IDs on every platform, context window, output limits, pricing, and migration resources. Claude Opus 4.5 is a deprecated model on the Claude API; Claude Opus 5.6 is the current Opus model."
---

**Deprecated.** Released November 24, 2025.

Claude Opus 4.5 is deprecated: it still works but is no longer recommended, and it retires on January 22, 2027. The recommended replacement is Claude Opus 5.6. [See Claude Opus 5.6](https://platform.claude.com/docs/en/models/opus-5-6/overview) · [Migrate to Claude Opus 5.6](https://platform.claude.com/docs/en/models/opus-5-6/migration-guide#migrating-from-claude-opus-45)

Model ID: `claude-opus-4-5-20251101`

Context window: 200K tokens · Max output: 64K tokens · Input pricing: $5 / MTok · Output pricing: $25 / MTok

[Announcement](https://www.anthropic.com/news/claude-opus-4-5)

## How it compares to the current lineup

| Model | Context | Max output | Price / MTok | Thinking | Default effort | Knowledge cutoff |
| :---- | :---- | :---- | :---- | :---- | :---- | :---- |
| [Claude Fable 5.2](https://platform.claude.com/docs/en/models/fable-5-2/overview) | 1M | 128K | $8 / $40 | Adaptive (always on) | `high` | Jun 2026 |
| [Claude Opus 5.6](https://platform.claude.com/docs/en/models/opus-5-6/overview) | 1M | 128K | $4 / $20 | Adaptive (always on) | `medium` | Oct 2026 |
| **Claude Opus 4.5** (this model) | 200K | 64K | $5 / $25 | Extended | `high` | May 2025 |
| [Claude Sonnet 5.6](https://platform.claude.com/docs/en/models/sonnet-5-6/overview) | 1M | 128K | $2 / $10 | Adaptive (always on) | `medium` | Oct 2026 |
| [Claude Haiku 5.5](https://platform.claude.com/docs/en/models/haiku-5-5/overview) | 1M | 128K | From $0.10 / $0.50 | Adaptive | `medium` | Jun 2026 |

* **Context:** On the current tokenizer (introduced with Claude Opus 4.7), 1M tokens is roughly 555K words or 2.5M Unicode characters. Earlier models, including Claude Opus 4.5, fit about 750K words in 1M tokens, so a 200K-token window holds roughly 150K words.
* **Max output:** The limit on the synchronous Messages API. On the Message Batches API, Claude Opus 5.5, Claude Opus 5, Claude Sonnet 5.5, Claude Sonnet 5, Claude Haiku 5.5, Claude Opus 4.8, Claude Opus 4.7, Claude Opus 4.6, and Claude Sonnet 4.6 support up to 300K output tokens with the `output-300k-2026-03-24` beta header.
* **Price / MTok:** Base input / output price per million tokens. Batch API requests are 50% off. Prompt caching reads cost 10% of the base input price (2.5% on Claude Fable 5.2, Claude Mythos 5.2, Claude Fable 5.1, and Claude Mythos 5.1; 5% on Claude Opus 5.6, Claude Opus 5.5, Claude Sonnet 5.6, and Claude Sonnet 5.5). See [Pricing](https://platform.claude.com/docs/en/about-claude/pricing) for the full list.
* **Thinking:** Adaptive thinking lets the model decide how much to think, steered by the effort setting. Extended thinking is the manual mode on earlier models, where you set the thinking budget with `budget_tokens`.
* **Default effort:** The default value of the effort parameter on the Claude API. Models without a value don’t support the parameter.
* **Knowledge cutoff:** The reliable knowledge cutoff, meaning the date through which the model’s knowledge is most extensive and reliable.
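
Because the tokenizers differ, per-token prices alone don't tell you what the same text costs on each model. The following rough sketch combines the words-per-token, context, price, and cache-read figures from this section. It assumes that Claude Opus 5.6 uses the current tokenizer, that the approximate word ratios hold for your text, and that 200K and 1M mean 200,000 and 1,000,000 tokens. `Figures`, `FIGURES`, and `estimate` are hypothetical names, not part of any SDK.

```python
import math
from typing import NamedTuple


class Figures(NamedTuple):
    """Hypothetical container for the figures listed on this page."""
    context_tokens: int
    words_per_mtok: int         # approximate words in 1M tokens
    input_usd_per_mtok: float
    cache_read_fraction: float  # cache read price as a share of base input


FIGURES = {
    "Claude Opus 4.5": Figures(200_000, 750_000, 5.0, 0.10),
    # Assumption: Claude Opus 5.6 uses the current tokenizer (~555K words).
    "Claude Opus 5.6": Figures(1_000_000, 555_000, 4.0, 0.05),
}


def estimate(words: int, model: str) -> dict:
    """Hypothetical helper: rough token count, fit, and input cost."""
    fig = FIGURES[model]
    tokens = math.ceil(words * 1_000_000 / fig.words_per_mtok)
    input_usd = tokens * fig.input_usd_per_mtok / 1_000_000
    return {
        "tokens": tokens,
        # Ignores the room that the response needs.
        "fits": tokens <= fig.context_tokens,
        "input_usd": input_usd,
        "cache_read_usd": input_usd * fig.cache_read_fraction,
    }


for name in FIGURES:
    result = estimate(100_000, name)
    print(f"{name}: ~{result['tokens']:,} tokens, ${result['input_usd']:.2f}")
```

Under these assumptions, a 100,000-word document is about 133K tokens ($0.67 of uncached input) on Claude Opus 4.5 and about 180K tokens ($0.72) on Claude Opus 5.6. Word ratios vary with the text, so treat the result as an estimate only.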

## Specifications

### Model IDs

| Platform | Model ID |
| :---- | :---- |
| Claude API | `claude-opus-4-5-20251101` |
| Claude API alias | `claude-opus-4-5` |
| [Amazon Bedrock (bedrock-runtime)](https://platform.claude.com/docs/en/build-with-claude/claude-on-amazon-bedrock-legacy) | `global.anthropic.claude-opus-4-5-20251101-v1:0` |
| [Claude Models on Google Cloud (Google managed)](https://platform.claude.com/docs/en/build-with-claude/claude-models-on-google-cloud/google-managed) | `claude-opus-4-5@20251101` |
| [Microsoft Foundry](https://platform.claude.com/docs/en/build-with-claude/claude-in-microsoft-foundry) | `claude-opus-4-5` |
| [Claude Platform on AWS](https://platform.claude.com/docs/en/build-with-claude/claude-platform-on-aws) | `claude-opus-4-5` |
| [Claude Models on Google Cloud (Anthropic managed)](https://platform.claude.com/docs/en/build-with-claude/claude-models-on-google-cloud/anthropic-managed) | `claude-opus-4-5-20251101` |
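
If you call Claude Opus 4.5 from more than one platform, keeping the IDs in a single lookup leaves one place to change when you migrate. This minimal sketch copies the ID strings from the table; the platform keys and the `model_id` and `has_date_suffix` helpers are hypothetical names chosen for illustration.

```python
# Keys are hypothetical labels; values come from the model ID table.
OPUS_4_5_IDS = {
    "claude-api": "claude-opus-4-5-20251101",
    "claude-api-alias": "claude-opus-4-5",
    "bedrock-runtime": "global.anthropic.claude-opus-4-5-20251101-v1:0",
    "gcp-google-managed": "claude-opus-4-5@20251101",
    "microsoft-foundry": "claude-opus-4-5",
    "claude-platform-aws": "claude-opus-4-5",
    "gcp-anthropic-managed": "claude-opus-4-5-20251101",
}


def model_id(platform: str) -> str:
    """Hypothetical helper: return the ID, or fail with the known platforms."""
    try:
        return OPUS_4_5_IDS[platform]
    except KeyError:
        known = ", ".join(sorted(OPUS_4_5_IDS))
        raise ValueError(f"unknown platform {platform!r}; use one of: {known}") from None


def has_date_suffix(platform: str) -> bool:
    """Hypothetical helper: True if the ID string contains the 20251101 date."""
    return "20251101" in model_id(platform)


print(model_id("gcp-google-managed"))        # claude-opus-4-5@20251101
print(has_date_suffix("microsoft-foundry"))  # False
```

The two Google Cloud offerings differ by one character (`@` versus `-` before the date), which is easy to miss when the IDs are scattered across a codebase.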

### Pricing

| Feature | Value |
| :---- | :---- |
| Input | $5 / MTok |
| Output | $25 / MTok |
| [5m cache write](https://platform.claude.com/docs/en/build-with-claude/prompt-caching) | $6.25 / MTok |
| [1h cache write](https://platform.claude.com/docs/en/build-with-claude/prompt-caching) | $10 / MTok |
| [Cache read](https://platform.claude.com/docs/en/build-with-claude/prompt-caching) | $0.50 / MTok |
| [Batch API](https://platform.claude.com/docs/en/build-with-claude/batch-processing) | 50% discount on input and output |

[Full price list](https://platform.claude.com/docs/en/about-claude/pricing)
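
To estimate the cost of a request, multiply each token count by its per-MTok rate and add the results. The following sketch uses the rates from the pricing table. It assumes that each input token is billed in exactly one category (uncached, cache write, or cache read), and it deliberately doesn't model how the batch discount interacts with cache rates. `RATES` and `request_cost` are hypothetical names.

```python
from decimal import Decimal

MTOK = Decimal(1_000_000)

# USD per million tokens, from the pricing table.
RATES = {
    "input": Decimal("5"),
    "output": Decimal("25"),
    "cache_write_5m": Decimal("6.25"),
    "cache_write_1h": Decimal("10"),
    "cache_read": Decimal("0.50"),
}


def request_cost(tokens: dict, batch: bool = False) -> Decimal:
    """Hypothetical helper: estimate USD cost from per-category token counts."""
    # Assumption: each token appears in exactly one category.
    if batch and any(kind.startswith("cache_") for kind in tokens):
        raise ValueError("batch pricing with caching is not modeled here")
    total = sum((RATES[kind] * count for kind, count in tokens.items()), Decimal(0))
    total /= MTOK
    # The Batch API takes 50% off input and output.
    return total / 2 if batch else total


cached = request_cost({"input": 10_000, "cache_read": 100_000, "output": 2_000})
batched = request_cost({"input": 10_000, "output": 2_000}, batch=True)
print(f"{cached:.2f}")   # 0.15
print(f"{batched:.2f}")  # 0.05
```

At these rates, a 5m cache write pays off after one read ($6.25 + $0.50 = $6.75 per MTok, versus $10 for two uncached requests). A 1h cache write needs two reads ($10 + 2 × $0.50 = $11, versus $15 for three uncached requests).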

### Capabilities

| Feature | Value |
| :---- | :---- |
| [Context window](https://platform.claude.com/docs/en/build-with-claude/context-windows) | 200K tokens |
| Max output | 64K tokens |
| [Thinking](https://platform.claude.com/docs/en/build-with-claude/thinking) | Extended |
| [Default effort](https://platform.claude.com/docs/en/build-with-claude/effort) | `high` |
| Input → output | Text and images → text |
| Reliable knowledge cutoff | May 2025 |
| Training data cutoff | Aug 2025 |
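
With extended thinking, you set the thinking budget yourself. This sketch builds a Messages API request body without sending it. The shape of the `thinking` object, the 1,024-token minimum budget, the rule that the budget must stay below `max_tokens`, and reading 64K as 64,000 tokens are assumptions to check against the Thinking documentation. `build_request` is a hypothetical helper.

```python
import json

MAX_OUTPUT_TOKENS = 64_000  # assumption: "64K" means 64,000
MIN_BUDGET_TOKENS = 1_024   # assumption: minimum thinking budget


def build_request(prompt: str, max_tokens: int, budget_tokens: int) -> dict:
    """Hypothetical helper: validate limits and return a request body."""
    if max_tokens > MAX_OUTPUT_TOKENS:
        raise ValueError("max_tokens exceeds the model's output limit")
    # Assumption: thinking tokens count toward max_tokens, so the budget
    # must be smaller to leave room for the visible answer.
    if not MIN_BUDGET_TOKENS <= budget_tokens < max_tokens:
        raise ValueError("budget_tokens must be at least 1024 and below max_tokens")
    return {
        "model": "claude-opus-4-5-20251101",
        "max_tokens": max_tokens,
        # Assumed field layout for extended thinking.
        "thinking": {"type": "enabled", "budget_tokens": budget_tokens},
        "messages": [{"role": "user", "content": prompt}],
    }


body = build_request("Summarize the trade-offs of this design.", 16_000, 10_000)
print(json.dumps(body, indent=2))
```

The body doesn't set an effort value, so the default of `high` should apply on the Claude API.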

### Availability

| Feature | Value |
| :---- | :---- |
| [Status](https://platform.claude.com/docs/en/about-claude/model-deprecations) | Deprecated |
| Released | November 24, 2025 |
| Deprecated | November 23, 2026 |
| Retires | January 22, 2027 |
| Platforms | Claude API, [Amazon Bedrock (bedrock-runtime)](https://platform.claude.com/docs/en/build-with-claude/claude-on-amazon-bedrock-legacy), [Claude Models on Google Cloud (Google managed)](https://platform.claude.com/docs/en/build-with-claude/claude-models-on-google-cloud/google-managed), [Microsoft Foundry](https://platform.claude.com/docs/en/build-with-claude/claude-in-microsoft-foundry), [Claude Platform on AWS](https://platform.claude.com/docs/en/build-with-claude/claude-platform-on-aws), [Claude Models on Google Cloud (Anthropic managed)](https://platform.claude.com/docs/en/build-with-claude/claude-models-on-google-cloud/anthropic-managed) |
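
The lifecycle dates can drive a simple startup or CI check, so that the retirement doesn't arrive unnoticed. This minimal sketch uses the dates from the availability table. It assumes that each status starts on its listed date, and it ignores time zones and any platform-specific schedule. The status labels and the `lifecycle_status` and `days_until_retirement` helpers are hypothetical.

```python
from datetime import date

# Dates from the availability table.
RELEASED = date(2025, 11, 24)
DEPRECATED = date(2026, 11, 23)
RETIRES = date(2027, 1, 22)


def lifecycle_status(today: date) -> str:
    """Hypothetical helper. Assumption: a status begins on its listed date."""
    if today >= RETIRES:
        return "retired"
    if today >= DEPRECATED:
        return "deprecated"
    if today >= RELEASED:
        return "active"
    return "unreleased"


def days_until_retirement(today: date) -> int:
    """Hypothetical helper: days remaining, clamped at zero."""
    return max((RETIRES - today).days, 0)


print(lifecycle_status(date(2026, 12, 1)))  # deprecated
print(days_until_retirement(DEPRECATED))    # 60
```

Passing the date as an argument keeps the helpers easy to test; in production code, pass `date.today()`.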

## Resources

<CardGroup cols={3}>
  <Card title="Migrate to Claude Opus 5.6" icon="arrows-left-right" href="https://platform.claude.com/docs/en/models/opus-5-6/migration-guide#migrating-from-claude-opus-45">
    What changes when moving from Claude Opus 4.5 to Claude Opus 5.6.
  </Card>

  <Card title="Claude Opus 5.6" icon="arrow-right" href="https://platform.claude.com/docs/en/models/opus-5-6/overview">
    The current Opus model: overview, specs, and resources.
  </Card>
</CardGroup>

## Reference

<CardGroup cols={3}>
  <Card title="System prompt" icon="text" href="https://platform.claude.com/docs/en/release-notes/system-prompts/overview#claude-opus-4-5">
    The system prompt Claude Opus 4.5 uses on claude.ai and the Claude apps.
  </Card>

  <Card title="System card" icon="file" href="https://www.anthropic.com/claude-opus-4-5-system-card">
    Safety evaluations and deployment decisions for Claude Opus 4.5.
  </Card>

  <Card title="Pricing" icon="coins" href="https://platform.claude.com/docs/en/about-claude/pricing">
    Full price list, including batch discounts and prompt caching rates.
  </Card>

  <Card title="Model IDs and versioning" icon="fingerprint" href="https://platform.claude.com/docs/en/about-claude/models/model-ids-and-versions">
    How model IDs, aliases, and pinned snapshots work.
  </Card>

  <Card title="Model deprecations" icon="clock" href="https://platform.claude.com/docs/en/about-claude/model-deprecations">
    Lifecycle status and retirement commitments for every Claude model.
  </Card>

  <Card title="Amazon Bedrock (bedrock-runtime)" icon="cloud" href="https://platform.claude.com/docs/en/build-with-claude/claude-on-amazon-bedrock-legacy">
    Claude Opus 4.5 is available through the `bedrock-runtime` endpoint (the InvokeModel and Converse APIs) and uses Bedrock-style model IDs.
  </Card>
</CardGroup>